# Ralph Loop Plugin

Implementation of the Ralph Wiggum technique for iterative, self-referential AI development loops in Claude Code.

## What is Ralph Loop?

Ralph Loop is a development methodology based on continuous AI agent loops. As Geoffrey Huntley describes it, **"Ralph is a Bash loop"**: a simple `while true` that repeatedly feeds the same prompt file to an AI agent, letting it improve its work iteratively until the task is complete.
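
A minimal sketch of that Bash loop, assuming a hypothetical `run_agent` function in place of a real agent CLI. The file names (`PROMPT.md`, `progress.txt`) and the three-pass stop condition are also assumptions, added so the example terminates:

```bash
workdir=$(mktemp -d)
# Assumption: PROMPT.md and progress.txt are illustrative file names.
echo "Make one more improvement" > "$workdir/PROMPT.md"
: > "$workdir/progress.txt"

# Hypothetical agent stand-in: copies the prompt from stdin into a file,
# so each pass leaves a trace on disk.
run_agent() {
  cat >> "$workdir/progress.txt"
}

while true; do
  # The same prompt file is fed in on every pass.
  run_agent < "$workdir/PROMPT.md"

  # Assumed stop condition: three passes recorded on disk.
  if [ "$(wc -l < "$workdir/progress.txt")" -ge 3 ]; then
    break
  fi
done
```

The loop itself keeps no state. Everything that carries over between passes lives in files.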

The technique is named after Ralph Wiggum from The Simpsons and embodies a philosophy of persistent iteration despite setbacks.

### Core Concept

This plugin implements Ralph using a **Stop hook** that intercepts Claude's exit attempts:

```bash
# You run ONCE:
/ralph-loop "Your task description" --completion-promise "DONE"

# Then Claude Code automatically:
# 1. Works on the task
# 2. Tries to exit
# 3. Stop hook blocks exit
# 4. Stop hook feeds the SAME prompt back
# 5. Repeats until the completion promise is output (or --max-iterations is reached)
```

The loop runs **inside your current session**, so you don't need an external Bash loop. The Stop hook in `hooks/stop-hook.sh` drives it by blocking normal session exit.

This creates a **self-referential feedback loop** where:
- The prompt never changes between iterations
- Claude's previous work persists in files
- Each iteration sees modified files and git history
- Claude improves the result autonomously by reading its own past work
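
This feedback loop can be simulated with a small sketch. It is not the contents of `hooks/stop-hook.sh`: `fake_claude`, `stop_hook`, the `block`/`allow` words, and the notes file are hypothetical names used only to show a fixed prompt, state kept on disk, and an exit that is blocked until the promise appears:

```bash
prompt="Add the next step to the notes file"  # never changes
promise="DONE"
notes=$(mktemp)  # assumption: a temp file stands in for the project files

# Hypothetical agent: reads past work, adds to it, finishes on step 3.
fake_claude() {
  step=$(( $(wc -l < "$notes") + 1 ))
  echo "step $step: $1" >> "$notes"
  if [ "$step" -ge 3 ]; then
    echo "<promise>DONE</promise>"
  else
    echo "still working"
  fi
}

# Hypothetical hook: allows the exit only if the promise is in the output.
stop_hook() {
  case "$1" in
    *"<promise>$promise</promise>"*) echo "allow" ;;
    *) echo "block" ;;
  esac
}

iteration=0
decision="block"
while [ "$decision" = "block" ]; do
  iteration=$((iteration + 1))
  decision=$(stop_hook "$(fake_claude "$prompt")")
  echo "iteration $iteration: $decision"
done
# iteration 1: block
# iteration 2: block
# iteration 3: allow
```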

## Quick Start

```bash
/ralph-loop "Build a REST API for todos. Requirements: CRUD operations, input validation, tests. Output <promise>COMPLETE</promise> when done." --completion-promise "COMPLETE" --max-iterations 50
```

Claude will:
- Implement the API iteratively
- Run tests and see failures
- Fix bugs based on test output
- Iterate until all requirements are met
- Output the completion promise when done

## Commands

### /ralph-loop

Start a Ralph loop in your current session.

**Usage:**
```bash
/ralph-loop "<prompt>" --max-iterations <n> --completion-promise "<text>"
```

**Options:**
- `--max-iterations <n>` - Stop after `<n>` iterations (default: unlimited)
- `--completion-promise <text>` - Exact phrase that signals completion (the example prompts ask Claude to output it inside `<promise>` tags)
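
A rough sketch of how the two options combine into a stop decision. The `should_stop` function is hypothetical. Like the stop hook, it checks the iteration limit before the promise, and it uses 0 for an omitted limit and an empty string for an omitted promise:

```bash
# Hypothetical helper. Arguments: iteration, max iterations, promise, output.
# A max of 0 or an empty promise means the option was not passed.
should_stop() {
  local iteration="$1" max="$2" promise="$3" output="$4"

  # The iteration limit is checked before the promise.
  if [ "$max" -gt 0 ] && [ "$iteration" -ge "$max" ]; then
    echo "stop: limit"
    return
  fi

  if [ -n "$promise" ]; then
    case "$output" in
      *"<promise>$promise</promise>"*) echo "stop: promise"; return ;;
    esac
  fi

  echo "continue"
}

should_stop 3 50 COMPLETE "<promise>COMPLETE</promise>"  # stop: promise
should_stop 50 50 COMPLETE "tests still failing"         # stop: limit
should_stop 999 0 "" "all done"                          # continue
```

In the last call neither option is set, so nothing in this sketch ever ends the loop.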

### /cancel-ralph

Cancel the active Ralph loop.

**Usage:**
```bash
/cancel-ralph
```

## Prompt Writing Best Practices

### 1. Clear Completion Criteria

❌ Bad: "Build a todo API and make it good."

✅ Good:
```markdown
Build a REST API for todos.

When complete:
- All CRUD endpoints working
- Input validation in place
- Tests passing (coverage > 80%)
- README with API docs
- Output: <promise>COMPLETE</promise>
```
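
Criteria like these work well because most of them can be checked mechanically. A minimal sketch, assuming a hypothetical `check_done` helper that receives the test exit status, an integer coverage percentage, and a README path (how you obtain those values depends on your test tooling):

```bash
# Hypothetical helper: prints the promise only if every criterion holds.
# Assumption: coverage is passed as an integer percentage.
check_done() {
  local tests_status="$1" coverage="$2" readme="$3"
  [ "$tests_status" -eq 0 ] || { echo "tests failing"; return 1; }
  [ "$coverage" -gt 80 ] || { echo "coverage too low"; return 1; }
  # -s only checks that the file exists and is non-empty.
  [ -s "$readme" ] || { echo "README missing"; return 1; }
  echo "<promise>COMPLETE</promise>"
}

readme=$(mktemp)
echo "# API docs" > "$readme"

check_done 0 80 "$readme" || true  # coverage too low
check_done 0 92 "$readme"          # <promise>COMPLETE</promise>
```

No comparable check exists for "make it good", so that prompt gives the loop no clear point at which to stop.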

### 2. Incremental Goals

❌ Bad: "Create a complete e-commerce platform."

✅ Good:
```markdown
Phase 1: User authentication (JWT, tests)
Phase 2: Product catalog (list/search, tests)
Phase 3: Shopping cart (add/remove, tests)

Output <promise>COMPLETE</promise> when all phases done.
```
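
Because the prompt is identical on every iteration, the current phase has to be inferred from files. One possible approach is sketched here, assuming a hypothetical progress file with one finished phase per line; `next_phase` and the short phase names are illustrative and not part of the plugin:

```bash
progress=$(mktemp)  # assumption: one finished phase name per line

# Hypothetical helper: prints the first unfinished phase, or the promise.
next_phase() {
  for phase in auth catalog cart; do
    # -x matches the whole line, -q suppresses output.
    if ! grep -qx "$phase" "$progress"; then
      echo "$phase"
      return
    fi
  done
  echo "<promise>COMPLETE</promise>"
}

next_phase                               # auth
echo "auth" >> "$progress"
next_phase                               # catalog
printf 'catalog\ncart\n' >> "$progress"
next_phase                               # <promise>COMPLETE</promise>
```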

### 3. Self-Correction

❌ Bad: "Write code for feature X."

✅ Good:
```markdown
Implement feature X following TDD:
1. Write failing tests
2. Implement feature
3. Run tests
4. If any fail, debug and fix
5. Refactor if needed
6. Repeat until all green
7. Output: <promise>COMPLETE</promise>
```
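
The run, fix, repeat cycle in steps 3 to 7 can be sketched as follows. The `add` function, `run_tests`, `apply_fix` (standing in for Claude's debugging), and the five-attempt cap are all hypothetical:

```bash
workdir=$(mktemp -d)
# Hypothetical first implementation with a deliberate bug (subtracts).
echo 'add() { echo $(($1 - $2)); }' > "$workdir/add.sh"

# Hypothetical test suite: sources the code in a subshell, checks one case.
run_tests() {
  ( . "$workdir/add.sh"; [ "$(add 2 3)" -eq 5 ] )
}

# Hypothetical stand-in for the debug-and-fix step.
apply_fix() {
  echo 'add() { echo $(($1 + $2)); }' > "$workdir/add.sh"
}

fixes=0
# Repeat until green, with an assumed cap of five attempts.
until run_tests || [ "$fixes" -ge 5 ]; do
  fixes=$((fixes + 1))
  apply_fix
done

# Output the promise only when the tests actually pass.
if run_tests; then
  echo "<promise>COMPLETE</promise>"
fi
```

The exit status of the test run is what gives each iteration an objective signal to correct against.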

### 4. Escape Hatches

Always use `--max-iterations` as a safety net to prevent infinite loops on impossible tasks:

```bash
# Recommended: always set a reasonable iteration limit
# (with no --completion-promise, this limit is the only automatic stop)
/ralph-loop "Try to implement feature X" --max-iterations 20

# In your prompt, include what to do if stuck:
# "After 15 iterations, if not complete:
#  - Document what's blocking progress
#  - List what was attempted
#  - Suggest alternative approaches"
```

**Note**: `--completion-promise` uses exact string matching against a single phrase, so it cannot express multiple completion conditions (like "SUCCESS" vs "BLOCKED"). Always rely on `--max-iterations` as your primary safety mechanism.
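
A small sketch of what exact matching implies: the text between the `<promise>` tags is extracted and compared case-sensitively. The `matches_promise` helper is hypothetical, and its `perl` extraction follows the hook's:

```bash
# Hypothetical helper. Arguments: expected promise, agent output.
matches_promise() {
  local found
  # Text of the first <promise>...</promise> pair, surrounding whitespace trimmed.
  found=$(printf '%s\n' "$2" | perl -0777 -pe 's/.*?<promise>(.*?)<\/promise>.*/$1/s; s/^\s+|\s+$//g')
  [ "$found" = "$1" ]  # exact, case-sensitive comparison
}

for candidate in SUCCESS success BLOCKED; do
  if matches_promise "SUCCESS" "<promise>$candidate</promise>"; then
    echo "$candidate: loop ends"
  else
    echo "$candidate: loop continues"
  fi
done
# SUCCESS: loop ends
# success: loop continues
# BLOCKED: loop continues
```

A blocked task never produces the matching phrase, so only the iteration limit or `/cancel-ralph` ends it.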

## Philosophy

Ralph embodies several key principles:

### 1. Iteration > Perfection
Don't aim for perfection on the first try. Let the loop refine the work.

### 2. Failures Are Data
"Deterministically bad" means failures are predictable and informative. Use them to tune prompts.

### 3. Operator Skill Matters
Success depends on writing good prompts, not just having a good model.

### 4. Persistence Wins
Keep trying until success. The loop handles retry logic automatically.

## When to Use Ralph

**Good for:**
- Well-defined tasks with clear success criteria
- Tasks requiring iteration and refinement (e.g., getting tests to pass)
- Greenfield projects where you can walk away
- Tasks with automatic verification (tests, linters)

**Not good for:**
- Tasks requiring human judgment or design decisions
- One-shot operations
- Tasks with unclear success criteria
- Production debugging (use targeted debugging instead)

## Real-World Results

- Generated 6 repositories overnight during testing at a Y Combinator hackathon
- Completed one $50k contract for $297 in API costs
- Created an entire programming language ("cursed") over 3 months

## Windows Compatibility

The Stop hook is a Bash script, so on Windows it requires Git for Windows (Git Bash) to run properly.

**Issue**: On Windows, the `bash` command may resolve to WSL bash (often misconfigured) instead of Git Bash, causing the hook to fail with errors like:
- `wsl: Unknown key 'automount.crossDistro'`
- `execvpe(/bin/bash) failed: No such file or directory`

**Workaround**: Edit the cached plugin's `hooks/hooks.json` to use Git Bash explicitly:

```json
"command": "\"C:/Program Files/Git/bin/bash.exe\" ${CLAUDE_PLUGIN_ROOT}/hooks/stop-hook.sh"
```

**Location**: `~/.claude/plugins/cache/claude-plugins-official/ralph-wiggum/<hash>/hooks/hooks.json`

**Note**: Use `Git/bin/bash.exe` (the wrapper with proper PATH), not `Git/usr/bin/bash.exe` (raw MinGW bash without utilities in PATH).
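
To tell these binaries apart, you can run `where bash` in Command Prompt and inspect each path it prints. A minimal sketch of that check, assuming default install locations (including `System32\bash.exe` for the WSL launcher); `classify_bash` is a hypothetical helper:

```bash
# Hypothetical helper: labels a bash.exe path.
# Assumption: default Git for Windows and WSL install locations.
classify_bash() {
  local path
  # Normalize Windows backslashes to forward slashes.
  path=$(printf '%s' "$1" | tr '\\' '/')
  case "$path" in
    */Git/usr/bin/bash.exe) echo "raw Git bash (avoid)" ;;
    */Git/bin/bash.exe)     echo "Git Bash wrapper (use this)" ;;
    */[Ss]ystem32/bash.exe) echo "WSL launcher (avoid)" ;;
    *)                      echo "unknown" ;;
  esac
}

classify_bash 'C:\Windows\System32\bash.exe'           # WSL launcher (avoid)
classify_bash 'C:\Program Files\Git\bin\bash.exe'      # Git Bash wrapper (use this)
classify_bash 'C:\Program Files\Git\usr\bin\bash.exe'  # raw Git bash (avoid)
```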

## Learn More

- Original technique: https://ghuntley.com/ralph/
- Ralph Orchestrator: https://github.com/mikeyobrien/ralph-orchestrator

## For Help

Run `/help` in Claude Code for detailed command reference and examples.
