---
description: "Cancel active Ralph Loop"
allowed-tools: ["Bash(test -f .claude/ralph-loop.local.md:*)", "Bash(rm .claude/ralph-loop.local.md)", "Read(.claude/ralph-loop.local.md)"]
hide-from-slash-command-tool: "true"
---

# Cancel Ralph

To cancel the Ralph loop:

1. Use Bash to check whether `.claude/ralph-loop.local.md` exists: `test -f .claude/ralph-loop.local.md && echo "EXISTS" || echo "NOT_FOUND"`

2. **If NOT_FOUND**: Report "No active Ralph loop found." and stop.

3. **If EXISTS**:
   - Read `.claude/ralph-loop.local.md` to get the current iteration number from the `iteration:` field
   - Remove the file using Bash: `rm .claude/ralph-loop.local.md`
   - Report: "Cancelled Ralph loop (was at iteration N)", where N is the value read from the `iteration:` field before the file was removed
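
For reference only, the steps above can be sketched as a single shell function. This is a minimal sketch, not something to execute as part of this command. The name `cancel_ralph` is hypothetical, `sed` and `head` stand in for the Read tool (neither is in `allowed-tools`), and it assumes the state file holds an unindented, unquoted line of the form `iteration: N`.

```shell
# Illustrative sketch only; cancel_ralph is a hypothetical name.
cancel_ralph() {
  state_file=".claude/ralph-loop.local.md"

  # Steps 1 and 2: no state file means there is no loop to cancel.
  if [ ! -f "$state_file" ]; then
    echo "No active Ralph loop found."
    return 0
  fi

  # Step 3: read the iteration number while the file still exists.
  # Assumption: the field is an unindented, unquoted "iteration: N" line.
  # sed and head stand in for the Read tool; only the first match is kept.
  iteration=$(sed -n 's/^iteration:[[:space:]]*//p' "$state_file" | head -n 1)

  # Report the cancellation only if the file was actually removed.
  rm "$state_file" || return 1
  echo "Cancelled Ralph loop (was at iteration ${iteration})"
}
```

The path is relative, so the sketch assumes it is called from the directory that contains `.claude/`. A second call after a successful cancellation takes the NOT_FOUND branch.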
