---
description: "Explain Ralph Loop plugin and available commands"
---

# Ralph Loop Plugin Help

Please explain the following to the user:

## What is Ralph Loop?

Ralph Loop implements the Ralph Wiggum technique, an iterative development methodology pioneered by Geoffrey Huntley that runs an AI agent in a continuous loop.

**Core concept:**
```bash
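# `:` always succeeds, so this repeats until interrupted
while :; do
  # Feed the same, unchanged prompt on every pass
  cat PROMPT.md | claude-code --continue
done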
```

The same prompt is fed to Claude repeatedly. The loop is "self-referential" because Claude sees its own previous work in the files and git history, not because its output is fed back as input.

**Each iteration:**
1. Claude receives the SAME prompt
2. Claude works on the task, modifying files
3. Claude tries to exit
4. The stop hook intercepts the exit and feeds in the same prompt again
5. Claude sees its previous work in the files
6. Claude improves on that work, repeating until completion
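
The cycle above can be simulated without Claude. This is a minimal sketch, not the plugin's implementation: `fake_claude`, `fake_stop_hook`, `progress.txt`, and the three-step goal are all hypothetical stand-ins that show the control flow.

```bash
#!/usr/bin/env bash
# Sketch only: every name below is a hypothetical stand-in.
workdir=$(mktemp -d)
progress="$workdir/progress.txt"
: > "$progress"   # start with an empty work file
prompt="Add steps to progress.txt until there are three."
iterations=0

# Stand-in for Claude: read earlier work, then extend it by one step.
fake_claude() {
  echo "received: $1"
  existing=$(( $(wc -l < "$progress") ))
  echo "step $((existing + 1))" >> "$progress"
}

# Stand-in for the stop hook: succeeds (blocks the exit) while work remains.
fake_stop_hook() {
  [ "$(( $(wc -l < "$progress") ))" -lt 3 ]
}

while :; do
  iterations=$((iterations + 1))
  fake_claude "$prompt"     # the prompt never changes
  fake_stop_hook || break   # exit is allowed only once the goal is met
done

echo "finished after $iterations iterations"   # finished after 3 iterations
```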

The technique is described as "deterministically bad in an undeterministic world": its failures are predictable, so you can improve results systematically by tuning the prompt.

## Available Commands

### /ralph-loop <PROMPT> [OPTIONS]

Start a Ralph loop in your current session.

**Usage:**
```
/ralph-loop "Refactor the cache layer" --max-iterations 20
/ralph-loop "Add tests" --completion-promise "TESTS COMPLETE"
```

**Options:**
- `--max-iterations <n>` - Stop automatically after `n` iterations
- `--completion-promise <text>` - Phrase Claude outputs in a `<promise>` tag to signal completion

**How it works:**
1. The command creates the `.claude/.ralph-loop.local.md` state file
2. Claude works on the task
3. When Claude tries to exit, the stop hook intercepts
4. The same prompt is fed back
5. Claude sees its previous work
6. The loop continues until the promise is detected or the iteration limit is reached
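
The stop-or-continue decision could look roughly like this. The state file holds YAML frontmatter (`iteration`, `max_iterations`, `completion_promise`) with the prompt as its body, `0` means "no limit", and the file is deleted on stop; the function names are hypothetical.

```bash
#!/usr/bin/env bash
cd "$(mktemp -d)" || exit 1   # scratch directory, so no real state is touched
state=".claude/.ralph-loop.local.md"

# The state file holds YAML frontmatter, followed by the prompt.
write_state() {
  mkdir -p .claude
  printf -- '---\niteration: %s\nmax_iterations: %s\ncompletion_promise: "%s"\n---\n%s\n' "$1" "$2" "$3" "$4" > "$state"
}

get_field() {
  sed -n '/^---$/,/^---$/{ /^---$/d; p; }' "$state" | sed -n "s/^$1: *//p" | sed 's/^"\(.*\)"$/\1/'
}

# Hypothetical handler for an exit attempt; $1 is Claude's latest output.
on_exit_attempt() {
  iter=$(get_field iteration)
  max=$(get_field max_iterations)
  promise=$(get_field completion_promise)
  finished=no

  # Stop if the exact promise tag appears in the output.
  case $1 in *"<promise>$promise</promise>"*) finished=yes ;; esac
  # Stop if the limit is reached (0 means no limit).
  if [ "$max" -gt 0 ] && [ "$iter" -ge "$max" ]; then finished=yes; fi

  if [ "$finished" = yes ]; then
    rm "$state"   # state is cleared when the loop ends
    echo stop
  else
    sed "s/^iteration: .*/iteration: $((iter + 1))/" "$state" > "$state.tmp" && mv "$state.tmp" "$state"
    echo continue
  fi
}

write_state 1 20 "TESTS COMPLETE" "Add tests"
on_exit_attempt "Two tests still fail."               # continue
on_exit_attempt "<promise>TESTS COMPLETE</promise>"   # stop
```

Either condition alone ends the loop, so combining both options gives a clean finish plus a safety cap.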

---

### /cancel-ralph

Cancel an active Ralph loop (removes the loop state file).

**Usage:**
```
/cancel-ralph
```

**How it works:**
- Checks for an active loop state file
- Removes `.claude/.ralph-loop.local.md`
- Reports the cancellation and the iteration count
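
These steps can be sketched as follows. The `cancel_loop` name is for illustration, not the command's actual code.

```bash
#!/usr/bin/env bash
cd "$(mktemp -d)" || exit 1   # scratch directory, so no real loop is cancelled
state=".claude/.ralph-loop.local.md"

# Hypothetical helper mirroring the three steps.
cancel_loop() {
  if [ ! -f "$state" ]; then
    echo "No active Ralph loop found."
    return 0
  fi
  # The state file's frontmatter contains an "iteration: N" line.
  # Read it before deleting the file.
  iter=$(sed -n 's/^iteration: //p' "$state")
  rm "$state"
  echo "Cancelled Ralph loop (was at iteration $iter)"
}

mkdir -p .claude
printf -- '---\niteration: 4\n---\n' > "$state"
cancel_loop   # Cancelled Ralph loop (was at iteration 4)
cancel_loop   # No active Ralph loop found.
```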

---

## Key Concepts

### Completion Promises

To signal completion, Claude must output the `--completion-promise` phrase inside a `<promise>` tag:

```
<promise>TASK COMPLETE</promise>
```

The stop hook looks for this specific tag. If the tag never appears and `--max-iterations` is not set, Ralph runs forever.
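
A minimal sketch of such a check shows why the tag matters. The `check_promise` name is hypothetical; it makes an exact, case-sensitive match on the text of the first tag, with surrounding whitespace trimmed.

```bash
#!/usr/bin/env bash
# Hypothetical check: $1 is Claude's output, $2 is the expected phrase.
check_promise() {
  # Extract and trim the text of the first <promise>...</promise> tag (it may span lines).
  found=$(printf '%s\n' "$1" \
    | perl -0777 -ne 'if (/<promise>(.*?)<\/promise>/s) { $t = $1; $t =~ s/^\s+|\s+$//g; print $t }')
  # The comparison is exact and case-sensitive.
  if [ -n "$found" ] && [ "$found" = "$2" ]; then
    echo stop
  else
    echo continue
  fi
}

check_promise "Done. <promise>TASK COMPLETE</promise>" "TASK COMPLETE"   # stop
check_promise "TASK COMPLETE" "TASK COMPLETE"                            # continue (no tag)
check_promise "<promise>ALMOST</promise>" "TASK COMPLETE"                # continue (wrong phrase)
```

Requiring the tag keeps a passing mention of the phrase from ending the loop early.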

### Self-Reference Mechanism

The "loop" doesn't mean Claude talks to itself. It means:
- The same prompt is repeated
- Claude's work persists in files
- Each iteration sees the previous attempts
- Claude builds incrementally toward the goal
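
A toy comparison illustrates the role of persistence. In this sketch, `attempt` and `run_three` are hypothetical, and `attempt` is assumed to have no memory other than its notes file.

```bash
#!/usr/bin/env bash
# Hypothetical worker: its only memory is the notes file passed as $1.
attempt() {
  previous=$(( $(wc -l < "$1") ))
  echo "attempt $((previous + 1))" >> "$1"
}

# Run three identical iterations, either keeping or wiping the notes each time,
# then print the last note.
run_three() {
  notes=$(mktemp)
  for _ in 1 2 3; do
    if [ "$1" = wipe ]; then : > "$notes"; fi
    attempt "$notes"
  done
  tail -n 1 "$notes"
  rm -f "$notes"
}

run_three keep   # attempt 3
run_three wipe   # attempt 1
```

The instruction is identical in both runs; only the run that keeps its files makes progress.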

## Example

### Interactive Bug Fix

```
/ralph-loop "Fix the token refresh logic in auth.ts. Output <promise>FIXED</promise> when all tests pass." --completion-promise "FIXED" --max-iterations 10
```

In your current session, you'll see Ralph:
- Attempt fixes
- Run tests
- See failures
- Iterate on the solution

## When to Use Ralph

**Good for:**
- Well-defined tasks with clear success criteria
- Tasks requiring iteration and refinement
- Iterative development with self-correction
- Greenfield projects

**Not good for:**
- Tasks requiring human judgment or design decisions
- One-shot operations
- Tasks with unclear success criteria
- Debugging production issues (use targeted debugging instead)

## Learn More

- Original technique: https://ghuntley.com/ralph/
- Ralph Orchestrator: https://github.com/mikeyobrien/ralph-orchestrator
